---
name: verify
description: Drive this repo's build/release scripts end-to-end without touching the network. Use when verifying changes to scripts/download_cli.py, scripts/build_wheel.py, scripts/update_cli_version.py, or scripts/_cli_version_validation.py.
---

# Verifying the build scripts

The SDK itself is a library (drive it through `import claude_agent_sdk`), but
the `scripts/` directory is a set of **CLIs** run by the release workflows.
Verify them by running them, not by importing them.

## NEVER run the real installer

`scripts/download_cli.py` shells out to `curl https://claude.ai/install.sh | bash`
(and the PowerShell equivalent). Running it for real **overwrites the `claude`
binary on the developer's machine**. Do not run `bash install.sh`, and do not
invoke `download_cli.py` with `latest`/`stable` (or any case variant) against
the real network.

Instead, put stub `curl` / `bash` / `powershell` on a temp `PATH` and drive the
script under `env -i` with an isolated `HOME` (so `find_installed_cli()` cannot
discover the real binary and copy it into `src/claude_agent_sdk/_bundled/`).
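
A cheap preflight can confirm the isolation holds before any script runs. This
is a minimal standalone sketch: the `resolve` helper and the no-op stubs are
hypothetical, and it assumes `/usr/bin:/bin` is the only system `PATH` the
sandbox needs.

```bash
SB=$(mktemp -d); mkdir -p "$SB/stub" "$SB/home"
for tool in curl bash powershell; do
  printf '#!/bin/sh\nexit 0\n' > "$SB/stub/$tool"   # placeholder no-op stub
  chmod +x "$SB/stub/$tool"
done

# Hypothetical helper: print the path a command name resolves to inside the
# scrubbed environment, or nothing if it does not resolve.
resolve() {
  env -i HOME="$SB/home" PATH="$SB/stub:/usr/bin:/bin" \
      /bin/sh -c 'command -v "$1" || true' sh "$1"
}

for tool in curl bash powershell; do
  [ "$(resolve "$tool")" = "$SB/stub/$tool" ] || echo "UNSAFE: $tool is not stubbed" >&2
done
[ -z "$(resolve claude)" ] || echo "UNSAFE: a real claude is on the sandbox PATH" >&2
```

This only covers `PATH` lookups; the empty `HOME` is what hides a per-user
install.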

## The harness

```bash
SB=$(mktemp -d); mkdir -p $SB/stub $SB/home $SB/repo/src/claude_agent_sdk
cp scripts/{download_cli.py,build_wheel.py,update_cli_version.py,_cli_version_validation.py} $SB/repo/scripts/
printf '__cli_version__ = "2.1.208"\n' > $SB/repo/src/claude_agent_sdk/_cli_version.py

cat > $SB/stub/curl <<'EOF'
#!/bin/bash
out=""; prev=""; for a in "$@"; do [ "$prev" = "-o" ] && out="$a"; prev="$a"; done
echo "[stub curl] argv: $*" >> "$MARKER"
[ -n "$out" ] && printf '%b' "${CURL_BODY:-#!/bin/bash\necho hi\n}" > "$out"
exit ${CURL_EXIT:-0}
EOF
cat > $SB/stub/bash <<'EOF'
#!/bin/bash
{ echo "[stub bash] argc=$#"; for a in "$@"; do echo "    <$a>"; done; } >> "$MARKER"
EOF
chmod +x $SB/stub/*

cd $SB/repo
env -i HOME=$SB/home PATH=$SB/stub:/usr/bin:/bin MARKER=$SB/m \
    CLAUDE_CLI_VERSION=2.1.208 .venv/bin/python scripts/download_cli.py
```

`run_command()` captures the child's output, so the stubs must log to the
`$MARKER` file; anything they print to stderr is swallowed.
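
Most checks then reduce to counting lines in that file. A minimal sketch,
assuming the `[stub <name>]` prefix the harness stubs write; the `stub_calls`
helper and the sample marker contents are hypothetical.

```bash
# Hypothetical helper: stub_calls MARKER NAME prints how often stub NAME ran.
stub_calls() {
  if [ -f "$1" ]; then
    grep -c "^\[stub $2\]" "$1" || true   # grep -c exits 1 on zero matches
  else
    echo 0                                # no marker file: no stub ever ran
  fi
}

# Made-up marker contents in the stubs' log format.
MARKER=$(mktemp)
printf '%s\n' '[stub curl] argv: -o x' '[stub curl] argv: -o x' \
              '[stub bash] argc=1' '    <x>' > "$MARKER"

stub_calls "$MARKER" curl   # prints 2
stub_calls "$MARKER" bash   # prints 1
```

The stubs append, so delete `$SB/m` between runs or the counts accumulate.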

## Flows worth driving

- **`update_cli_version.py <version>`**: the whole validator surface is
  reachable here. A concrete version writes the file; `latest`/`stable`,
  `v2.1.207`, `next`, `2.1`, and a quote-breakout string each exit 1 with a
  distinct message and leave the file untouched.
- **`build_wheel.py --skip-sdist`**: reads the pin, then chains into
  `download_cli.py`. Rewrite `_cli_version.py` in the sandbox to hold a moving
  tag, single quotes, or garbage, and also try deleting it: each case must fail
  *before* any subprocess is spawned. `--cli-version <v>` bypasses the pin
  (intentional escape hatch; the release workflow does not use it).
- **`download_cli.py`**: set `CURL_BODY` to an HTML error page, or serve an
  empty body (this needs its own stub; see Gotchas), to prove the body check
  refuses it with no retry; empty the `PATH` to prove a missing `curl` fails
  fast in one attempt; set `CURL_EXIT=22` to prove a genuine transient failure
  still gets all three attempts.
- **The Windows path is unreachable on Linux.** It is behind
  `platform.system() == "Windows"`. Drive it with a small runner that applies
  `patch.object(m.platform, "system", return_value="Windows")`, plus a stub
  `powershell` that reads the `-Command` text and honours
  `$env:CLAUDE_CLI_INSTALL_SCRIPT`. This is the one place where forcing the
  platform is legitimate.
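
The `update_cli_version.py` rejections can be swept in one loop that checks
both halves of the claim (exit 1, file untouched). A minimal sketch: the two
helpers and the exact quote-breakout string are hypothetical.

```bash
# Hypothetical helper: expect_reject FILE CMD...
# Succeeds only if CMD exits 1 and FILE's checksum is unchanged.
expect_reject() {
  pin=$1; shift
  before=$(cksum < "$pin")
  rc=0; "$@" || rc=$?
  [ "$rc" -eq 1 ] && [ "$(cksum < "$pin")" = "$before" ]
}

# Hypothetical helper: check_bad_versions FILE CMD...
# Appends each bad version to CMD and reports ok/FAIL. CMD's own output is
# left visible so the rejection messages can be compared by eye.
check_bad_versions() {
  pin=$1; shift
  # The last entry is an assumed example of a quote-breakout string.
  for v in latest stable v2.1.207 next 2.1 '1.0.0"; import os; "'; do
    if expect_reject "$pin" "$@" "$v"; then
      printf 'ok   %s\n' "$v"
    else
      printf 'FAIL %s\n' "$v"
    fi
  done
}
```

From `$SB/repo`, pass `src/claude_agent_sdk/_cli_version.py` as the file,
followed by an absolute interpreter path and `scripts/update_cli_version.py`
(assuming the copied script writes to the sandbox's pin file).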

## Gotchas

- `${CURL_BODY:-default}` treats an *empty* body as unset. Use a separate stub
  that does `: > "$out"` to test the empty-body branch.
- The retry path really sleeps (jitter up to 5s, then 2s + 4s). A full
  three-attempt run takes ~10s; budget for it rather than assuming a hang.
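
The empty-body gotcha and its workaround can be sketched as follows; the
`stub-empty` directory name is hypothetical.

```bash
CURL_BODY=""
echo "[${CURL_BODY:-default}]"   # prints [default]: ":-" also replaces empty
echo "[${CURL_BODY-default}]"    # prints []: "-" only replaces unset

# Separate curl stub in a hypothetical directory: truncate the -o target.
SB=${SB:-$(mktemp -d)}; mkdir -p "$SB/stub-empty"
cat > "$SB/stub-empty/curl" <<'EOF'
#!/bin/sh
out=""; prev=""; for a in "$@"; do [ "$prev" = "-o" ] && out="$a"; prev="$a"; done
printf '[stub curl] argv: %s\n' "$*" >> "$MARKER"
if [ -n "$out" ]; then : > "$out"; fi
EOF
chmod +x "$SB/stub-empty/curl"
```

Put `$SB/stub-empty` ahead of `$SB/stub` on the sandbox `PATH` so only `curl`
changes and the `bash` stub still applies.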
